# Computer Toolset Quickstart

The minimal VNC example of Claude's computer toolset (`computer_toolset_20260801`), in Python and TypeScript. You declare one toolset entry in `tools`. The model calls each desktop action (`screenshot`, `left_click`, `type` and the rest) as its own tool, and a driver runs those calls on a desktop.

The example driver is a few hundred lines. It drives one desktop over VNC (the RFB protocol) and implements ten of the toolset's tools. It exists to show the interface and is not production code.

| File | What it is |
| --- | --- |
| `run.py` / `run.ts` | The quickstart: builds the example driver, hands it to the tool runner and prints the model's messages. Start here. |
| `exercise.py` / `exercise.ts` | The same toolset driven without a model: sends the calls a model would send to your VNC server and prints what the model would see. |
| `vnc_computer.py` / `vnc-computer.ts` | The example driver: a subclass of the SDK's abstract computer toolset, one desktop over raw RFB. |

> [!WARNING]
> What is on the screen steers what the model does next, and a focused terminal runs whatever it types. Run this against a throwaway desktop inside a sandbox, not against your own.
>
> The VNC server runs without a password, so keep it on localhost (`-localhost`, in both server commands below). From a container, publish its port to the host's loopback only (`-p 127.0.0.1:5900:5900`).
>
> Before you point it at anything else, read "Running a computer toolset safely" in the SDK's tool helper docs: [Python](https://github.com/anthropics/anthropic-sdk-python/blob/main/computer-toolset.md#running-a-computer-toolset-safely), [TypeScript](https://github.com/anthropics/anthropic-sdk-typescript/blob/main/computer-toolset.md#running-a-computer-toolset-safely).

## Install

You need:

- an Anthropic API key in `ANTHROPIC_API_KEY`;
- an Anthropic SDK with the computer toolset helpers: `anthropic` 2.0 or later in Python (`anthropic.tools.computer`), `@anthropic-ai/sdk` 1.0 or later in TypeScript (`@anthropic-ai/sdk/helpers/beta/toolsets`). `requirements.txt` and `package.json` pin them;
- Python 3.10+ or Node.js 20+;
- a VNC server without a password, on a screen no larger than 1920×1200. TigerVNC's `Xvnc` is one process and needs nothing else (`apt install tigervnc-standalone-server`); `-SecurityTypes None` turns off the password it asks for by default:

```bash
Xvnc :1 -geometry 1280x800 -depth 24 -SecurityTypes None -localhost -rfbport 5900 &
DISPLAY=:1 xterm -geometry 160x50 &
```

`x11vnc` in front of an existing X display also works (`x11vnc -display :0 -nopw -localhost -forever`). It polls the screen, so a screenshot taken right after an input can still show the screen as it was before that input. The model then repeats the action or takes another screenshot.
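
One way a driver could soften that lag is to capture again until the frame differs from the one taken before the input. This is a minimal sketch, not the example driver's code: `screenshot_after_change`, the `capture` callable and the timing values are hypothetical.

```python
import time
from typing import Callable


def screenshot_after_change(  # hypothetical helper
    capture: Callable[[], bytes],  # assumed: returns the current frame's bytes
    before: bytes,
    timeout: float = 3.0,  # assumed timing values
    interval: float = 0.2,
) -> bytes:
    """Capture until the frame differs from `before` or the timeout passes."""
    deadline = time.monotonic() + timeout
    frame = capture()
    while frame == before and time.monotonic() < deadline:
        time.sleep(interval)
        frame = capture()
    # May still equal `before`: some inputs change nothing on screen.
    return frame


# A fake server that lags by two captures.
frames = iter([b"old", b"old", b"new"])
latest = screenshot_after_change(lambda: next(frames), b"old", interval=0.01)
print(latest)  # b'new'
```

The timeout matters because an input that changes nothing looks the same as a lagging server.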

Then install the dependencies for the language you want. Python:

```bash
cd computer-toolset/python
python -m venv .venv && source .venv/bin/activate
pip install -r requirements.txt
```

TypeScript:

```bash
cd computer-toolset/typescript
npm install
```
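
To check that the server is up and asks for no password, you can run the first two steps of the RFB handshake yourself. This sketch follows the handshake in RFC 6143 (a 12-byte version banner, then a list of security types, where `None` is type 1). The helpers `offers_no_auth` and `probe` are hypothetical and not part of the quickstart.

```python
import io
import socket
from typing import BinaryIO, Callable

SECURITY_NONE = 1  # RFB security type "None"


def offers_no_auth(reader: BinaryIO, send: Callable[[bytes], object]) -> bool:
    """Hypothetical helper: True for RFB 3.7+ offering the None security type."""
    banner = reader.read(12)  # for example b"RFB 003.008\n"
    if len(banner) != 12 or not banner.startswith(b"RFB "):
        raise ConnectionError(f"not an RFB server: {banner!r}")
    version = (int(banner[4:7]), int(banner[8:11]))
    if version < (3, 7):
        return False
    # Reply with a version no newer than the server's.
    send(b"RFB 003.007\n" if version == (3, 7) else b"RFB 003.008\n")
    count = reader.read(1)
    if not count:
        raise ConnectionError("server closed the connection")
    # One byte per offered type; a count of 0 means the server refused us.
    return SECURITY_NONE in reader.read(count[0])


def probe(host: str, port: int) -> bool:
    """Hypothetical helper: run the check against a live server."""
    with socket.create_connection((host, port), timeout=5) as sock:
        with sock.makefile("rb") as reader:
            return offers_no_auth(reader, sock.sendall)


# A canned server reply: RFB 3.8 offering one type, None.
canned = io.BytesIO(b"RFB 003.008\n\x01\x01")
print(offers_no_auth(canned, lambda data: None))  # True
```

With `Xvnc` running as above, `probe("127.0.0.1", 5900)` should return `True`.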

## Run

```bash
python run.py "Open a terminal, run date, and tell me today's date and time zone"     # Python
npm run start -- "Open a terminal, run date, and tell me today's date and time zone"  # TypeScript
```

The whole command line is the task. `run.ts` reads no options, so even `--help` goes to the model. `run.py` answers `--help` itself.

`run` prints each of the model's messages as it arrives: its tool calls, then its final answer. It uses only the SDK's abstract toolset, so another driver works the same way: build it, pass it in `tools`, loop over the tool runner, and close the driver when the loop ends.
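
That lifecycle can be sketched without the SDK. `run_task`, `FakeDriver` and `fake_runner` are hypothetical stand-ins, not SDK names; `close()` is the toolset's own method. See `run.py` for the real calls.

```python
from contextlib import closing


def run_task(driver, make_runner, show=print):
    """Hypothetical: loop over the runner, then close the driver."""
    # closing() calls driver.close() even if the loop raises.
    with closing(driver):
        for message in make_runner(tools=[driver]):
            show(message)


class FakeDriver:  # hypothetical stand-in for a real driver
    closed = False

    def close(self):  # the method name the SDK's toolset uses
        self.closed = True


def fake_runner(tools):  # hypothetical stand-in for the SDK's tool runner
    yield "tool call: screenshot"
    yield "final answer"


driver = FakeDriver()
run_task(driver, fake_runner)
```

Closing in a context manager releases the VNC connection on errors and on Ctrl-C as well as on a normal finish.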

Before each action other than a screenshot, `run` shows you the call and runs it only if you answer `y`. It does this through the toolset's `confirm` option. `exercise` passes a `confirm` that approves every call.
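
The two policies come down to a few lines each. In Python the callback receives a `BetaComputerConfirmContext` (the tool name in `member`, its input in `input`) and returns a boolean. The names `make_confirm`, `approve_all` and `fake_context` are this sketch's own; check the SDK's tool helper docs for more on `confirm`.

```python
import json
from types import SimpleNamespace
from typing import Any, Callable

from anthropic.tools.computer import BetaComputerConfirmContext

# Signature: (context) -> run the call?
Confirm = Callable[[BetaComputerConfirmContext], bool]


def make_confirm(ask: Callable[[str], str] = input) -> Confirm:
    """Hypothetical: ask before everything except a screenshot."""

    def confirm(context: BetaComputerConfirmContext) -> bool:
        if context.member == "screenshot":
            return True  # reads the screen, sends no input
        # Anything other than "y" declines the call.
        return ask(f"{context.member} {json.dumps(context.input.to_dict())} run? [y/N] ").strip() == "y"

    return confirm


def approve_all(context: BetaComputerConfirmContext) -> bool:
    """Hypothetical: the no-questions policy, as `exercise` uses."""
    return True


def fake_context(member: str, args: dict[str, Any]) -> Any:
    """Hypothetical: a stand-in for the SDK's context."""
    return SimpleNamespace(member=member, input=SimpleNamespace(to_dict=lambda: args))


# A scripted user who just presses Enter.
confirm = make_confirm(ask=lambda prompt: "")
print(confirm(fake_context("screenshot", {})))          # True
print(confirm(fake_context("type", {"text": "date"})))  # False
```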

These environment variables override the defaults:

| Variable | Effect |
| --- | --- |
| `VNC_HOST` | The VNC server's host. Default: `127.0.0.1`. |
| `VNC_PORT` | The VNC server's port. Default: `5900`. |
| `MODEL` | The model to run. Default: `claude-sonnet-5-5`. |
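
A minimal sketch of reading these variables with the defaults from the table. `load_settings` and `is_loopback` are hypothetical, and the loopback check is an addition that enforces the warning at the top; the quickstart is not stated to perform it.

```python
import ipaddress
from typing import Mapping


def is_loopback(host: str) -> bool:
    """Hypothetical: True for "localhost" or a literal loopback address."""
    if host == "localhost":
        return True
    try:
        return ipaddress.ip_address(host).is_loopback
    except ValueError:
        return False  # other hostnames are not resolved here, so not trusted


def load_settings(env: Mapping[str, str]) -> tuple[str, int, str]:
    """Hypothetical: return (host, port, model); pass os.environ as `env`."""
    host = env.get("VNC_HOST", "127.0.0.1")
    port = int(env.get("VNC_PORT", "5900"))
    model = env.get("MODEL", "claude-sonnet-5-5")
    # Added check, not from the quickstart: the server has no password.
    if not is_loopback(host):
        raise ValueError(f"refusing non-loopback VNC host: {host}")
    return host, port, model


print(load_settings({"VNC_PORT": "5901"}))  # ('127.0.0.1', 5901, 'claude-sonnet-5-5')
```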

## Exercise the toolset without a model

`exercise` needs no API key. It connects the driver to the VNC server and sends the calls a model would send, through the entry point the tool runner uses:

```bash
python exercise.py        # Python
npm run exercise          # TypeScript
```

It prints each `tool_result` as the model would see it, with screenshot bytes elided. Six calls are answered: `screenshot`, a `left_click` at the screen's centre, `type`, `key`, `wait` and a second `screenshot` (retried for a few seconds if the server lags). Two are refused with `is_error`: a `left_click` one pixel off the screen, and `zoom`, which the driver leaves out.

It exits non-zero if any call comes back differently from this.

## What the example driver implements, and what it leaves out

Implemented: `screenshot` (the whole screen, as it is), `left_click`, `right_click`, `double_click`, `triple_click`, `mouse_move`, `scroll`, `type`, `key` (a name such as `Return` or `Page_Up`, a single character, or a chord such as `ctrl+s`) and `wait`. The SDK supplies the rest: the tool schemas, the refusal of tools the driver doesn't implement, and the tool runner.
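
RFB identifies keys by X11 keysym, so the three forms of `key` all reduce to a sequence of presses and releases. A minimal sketch, assuming left-hand modifiers and a deliberately small name table; `keysym` and `key_presses` are hypothetical and the example driver may differ.

```python
# A small subset of X11 keysyms; mapping modifiers to the left-hand keys is an assumption.
NAMED = {
    "Return": 0xFF0D,
    "Page_Up": 0xFF55,
    "shift": 0xFFE1,  # Shift_L
    "ctrl": 0xFFE3,   # Control_L
    "alt": 0xFFE9,    # Alt_L
}


def keysym(name: str) -> int:
    """Hypothetical: map a key name or one printable ASCII character to a keysym."""
    if name in NAMED:
        return NAMED[name]
    if len(name) == 1 and 0x20 <= ord(name) <= 0x7E:
        return ord(name)  # printable ASCII keysyms equal their code points
    raise ValueError(f"unknown key: {name!r}")


def key_presses(spec: str) -> list[tuple[int, bool]]:
    """Hypothetical: (keysym, is_down) pairs, released in reverse order."""
    # A lone "+" is a character, not a chord separator.
    names = [spec] if len(spec) == 1 else spec.split("+")
    syms = [keysym(name) for name in names]
    return [(s, True) for s in syms] + [(s, False) for s in reversed(syms)]


print([(hex(s), down) for s, down in key_presses("ctrl+s")])
# [('0xffe3', True), ('0x73', True), ('0x73', False), ('0xffe3', False)]
```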

A click without a coordinate lands where the pointer last was, and a modifier chord in a click's `text` is held down for the duration of the click.

Left out:

- every other tool: `zoom`, `left_click_drag`, `left_mouse_down`, `left_mouse_up`, `middle_click`, `hold_key` and `cursor_position`;
- scaling: the screen is sent as it is, and on connecting the driver refuses a screen wider than 1920 or taller than 1200 pixels. A larger screen may need to be scaled down to fit the model's image limits, with the model's coordinates scaled back up;
- a VNC password and servers older than RFB 3.7: the driver speaks RFB 3.7 or newer to a server that offers the `None` security type;
- any encoding other than Raw: each screenshot transfers the whole screen uncompressed, about 4 MB at 1280×800 (at 4 bytes per pixel), which is fine on localhost and slow elsewhere;
- a screen that changes size while the driver is connected;
- capitalising a letter under a held shift: `shift+a` types `a`, not `A`;
- a bound on `wait`: the driver sleeps for whatever duration the model asks;
- recovery when the server stops answering: a screenshot waits 10 seconds, then fails, and so does every later one. Reconnect by building a new driver.

A production driver needs most of this list. The SDK guide linked above covers each part.
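
As one example, scaling needs a single factor applied in both directions: shrink the screenshot by it, and divide the model's coordinates by it. A minimal sketch; `fit_scale` and `to_screen` are hypothetical, and the bounds (1568 pixels on the long edge, 1,150,000 pixels in total) are the ones in the computer use tool docs' scaling example.

```python
import math


def fit_scale(width: int, height: int, max_long_edge: int = 1568, max_pixels: int = 1_150_000) -> float:
    """Hypothetical: one factor for both axes, keeping the aspect ratio, never enlarging."""
    # The default bounds are those in the computer use tool docs' scaling example.
    return min(1.0, max_long_edge / max(width, height), math.sqrt(max_pixels / (width * height)))


def to_screen(x: int, y: int, scale: float, width: int, height: int) -> tuple[int, int]:
    """Hypothetical: map a point on the scaled screenshot back to the real screen."""
    # Clamp so rounding cannot push the point past the last pixel.
    return min(round(x / scale), width - 1), min(round(y / scale), height - 1)


width, height = 3840, 2160
scale = fit_scale(width, height)
print(round(width * scale), round(height * scale))  # 1430 804
print(to_screen(715, 402, scale, width, height))    # (1920, 1080)
```

Check the model's coordinate against the scaled size before mapping it back, so the clamp absorbs only rounding and an off-screen click is still refused.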
